Context management

Lesson 6 · 7 min

Context is Claude's working memory. Every file it reads, every command it runs, and every message you send takes up space in the context window.

What is the Context Window?

Think of the context window as the amount of information Claude can hold in memory at once. Each time you enter a prompt, and each time Claude reads a file, makes a tool call, or receives a tool call result, the context window fills a little more. Because that space is finite, it pays to be deliberate about how you use it.

[Figure: Diagram showing the context window as a grid of tokens, some taken and most available]
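One way to picture this is as a fixed budget that every event draws from. Here's a minimal sketch of that idea. The ContextWindow class, the limit, and all the token counts are made up for illustration; this is not how Claude Code tracks usage internally.

```python
from dataclasses import dataclass, field


@dataclass
class ContextWindow:
    """Hypothetical model: one fixed token budget shared by every event."""
    limit: int
    entries: list = field(default_factory=list)  # (kind, tokens) pairs

    def add(self, kind: str, tokens: int) -> None:
        # Prompts, file reads, tool calls, and results all share one budget.
        self.entries.append((kind, tokens))

    @property
    def used(self) -> int:
        return sum(tokens for _, tokens in self.entries)

    @property
    def free(self) -> int:
        return self.limit - self.used


# Assumption: the limit and token counts are illustrative only.
window = ContextWindow(limit=10_000)
window.add("prompt", 200)
window.add("file read", 3_000)
window.add("tool call", 100)
window.add("tool result", 1_500)
print(window.used, window.free)  # 4800 5200
```

In this toy example, your prompt is the smallest part of the cost next to the file read and the tool result.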

What Happens When Context Fills Up

When you approach the limit, Claude Code automatically compacts the context window. Compaction summarizes the important details and removes unnecessary tool call results to free up space. Because a summary replaces the original conversation, some details can be lost along the way.

[Figure: Claude Code showing 'Compacting conversation...' as it summarizes the context]

[Figure: Claude Code displaying a compact summary of the previous conversation, including key technical concepts and files]
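To see why compaction frees space but can lose details, here's a rough sketch. Everything in it is an assumption for illustration: word counts stand in for tokens, the 80% threshold is invented, all tool results are dropped, and a naive "keep the first sentence" rule stands in for the real summarization.

```python
def size(history):
    # Assumption: word count stands in for token count.
    return sum(len(text.split()) for _, text in history)


def summarize(texts):
    # Hypothetical summarizer: keep only the first sentence of each message.
    return " ".join(text.split(". ")[0].rstrip(".") + "." for text in texts)


def maybe_compact(history, limit, threshold=0.8):
    # Assumption: the 0.8 threshold is illustrative, not the real trigger.
    if size(history) < threshold * limit:
        return history  # still enough room, so leave the history alone
    # Drop tool results, then replace what remains with one summary entry.
    kept = [text for kind, text in history if kind != "tool_result"]
    return [("summary", summarize(kept))]


history = [
    ("user", "Fix the login bug. It only happens on Safari."),
    ("tool_result", "log line " * 20),
    ("assistant", "Patched the cookie check. Tests pass."),
]
compacted = maybe_compact(history, limit=60)
print(size(history), size(compacted))  # 55 8
print(compacted[0][1])  # Fix the login bug. Patched the cookie check.
```

The history shrinks from 55 words to 8, but the detail about Safari is gone.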

Commands

You can run compaction manually with the /compact command, which summarizes the conversation up to that point. It's handy when you want to free up context space while keeping a memory of what you previously worked on.

[Figure: The /compact command in Claude Code's autocomplete menu]

If you want to start from scratch with no memory of the previous conversation, run /clear. This removes the entire conversation history from the context, with no summary left behind.

[Figure: Running /clear in Claude Code to start a fresh session]
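The difference between /compact and /clear comes down to what is left afterward. This small sketch mimics both on a toy session; the Session class and its one-line summary format are hypothetical, not part of Claude Code.

```python
class Session:
    """Hypothetical stand-in for a conversation history."""

    def __init__(self):
        self.history = []

    def send(self, message):
        self.history.append(message)

    def compact(self):
        # Like /compact: many entries shrink to one short summary.
        if self.history:
            count, last = len(self.history), self.history[-1]
            self.history = [f"Summary of {count} messages, last: {last}"]

    def clear(self):
        # Like /clear: nothing from the conversation is kept.
        self.history = []


session = Session()
for message in ["read the router", "add a route", "write tests"]:
    session.send(message)

session.compact()
after_compact = list(session.history)
print(after_compact)  # ['Summary of 3 messages, last: write tests']

session.clear()
print(session.history)  # []
```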

To check the state of your context, run the /context command. You'll get a high-level overview of your context size, the categories taking up the most space, and a visual graphic showing the breakdown.

[Figure: Output of the /context command showing the context usage breakdown as a bar chart]
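A breakdown like this is essentially each category's share of the total budget. Here's a minimal sketch of that calculation; the category names, numbers, and layout are assumptions and won't match the real /context output.

```python
def render_usage(usage, limit, width=20):
    """Hypothetical report: total usage plus one bar per category."""
    lines = [f"{sum(usage.values())}/{limit} tokens used"]
    # List the largest categories first so the biggest consumer stands out.
    for name, tokens in sorted(usage.items(), key=lambda item: item[1], reverse=True):
        share = tokens / limit
        bar = "#" * round(share * width)
        lines.append(f"{name:<10} {bar:<{width}} {share:.0%}")
    return lines


# Assumption: made-up categories and token counts.
usage = {"messages": 30_000, "files": 50_000, "tools": 10_000}
report = render_usage(usage, limit=100_000)
print("\n".join(report))
```

The top row after the total is the first place to look when you want to free up space.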

When to Use Which

A general rule of thumb:

  • Use /compact when you're working on a specific feature and running up against the context limit but need to continue. Keeping the context relevant to your current feature is important.

  • Use /clear when you want to start a new feature, so the previous conversation doesn't bias the new work. Put anything you want Claude to remember across sessions in your CLAUDE.md file so it doesn't have to rediscover it from scratch.

    [Figure: A CLAUDE.md file with commands, important notes, and architecture sections]
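The rule of thumb above can be written out as a tiny decision helper. This is just a sketch to make the logic explicit; the next_steps function and its parameters are hypothetical.

```python
def next_steps(new_feature, near_limit, has_lasting_notes=False):
    """Hypothetical helper: suggest what to do with the current context."""
    if new_feature:
        # Save anything worth remembering before the history is cleared.
        steps = ["update CLAUDE.md"] if has_lasting_notes else []
        return steps + ["/clear"]
    if near_limit:
        # Same feature but running out of room: summarize and continue.
        return ["/compact"]
    return []  # plenty of room, so keep working


print(next_steps(new_feature=False, near_limit=True))
# ['/compact']
print(next_steps(new_feature=True, near_limit=False, has_lasting_notes=True))
# ['update CLAUDE.md', '/clear']
```

The order matters in the second case: write your notes down first, then clear.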

Tips for Saving Context Space

Be specific. A vague prompt is shorter, but it often costs more context in the long run. Without clear instructions, Claude has to explore more of your codebase and work out what you meant, and that takes up far more context space than a detailed prompt would.
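A quick back-of-the-envelope sketch shows how this trade-off can play out. The task_cost function and every number in it are assumptions chosen for illustration, not measurements.

```python
def task_cost(prompt_tokens, files_read, reasoning_tokens, tokens_per_file=2_000):
    """Hypothetical cost model: prompt + file exploration + reasoning."""
    return prompt_tokens + files_read * tokens_per_file + reasoning_tokens


# Assumption: a short, vague prompt leads Claude to open many files.
vague = task_cost(prompt_tokens=10, files_read=8, reasoning_tokens=1_500)

# Assumption: a longer prompt that names the relevant files needs fewer reads.
specific = task_cost(prompt_tokens=150, files_read=2, reasoning_tokens=300)

print(vague, specific)  # 17510 4450
```

Under these assumptions, spending 140 extra tokens on the prompt saves about 13,000 tokens overall.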

Manage your MCP servers. By default, a connected MCP server loads only its tool names and instructions into context, and Claude loads a tool's full details when it needs that tool. Each server still takes some space, so if you have servers configured for things unrelated to the current project, consider turning them off.
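Here's a minimal sketch of that accounting: every enabled server pays a fixed cost up front, and a tool's full details count only once the tool is needed. The server names, tool names, and token counts are all hypothetical.

```python
NAME_TOKENS = 10  # assumption: cost of listing one tool name

# Hypothetical servers: instruction cost plus full-detail cost per tool.
SERVERS = {
    "database": {"instructions": 300, "tools": {"query": 800, "migrate": 600}},
    "calendar": {"instructions": 200, "tools": {"list_events": 500, "create_event": 700}},
}


def context_cost(enabled, needed_tools):
    total = 0
    for name in enabled:
        server = SERVERS[name]
        total += server["instructions"]  # always loaded
        for tool, detail_tokens in server["tools"].items():
            total += NAME_TOKENS  # tool names are always loaded
            if tool in needed_tools:
                total += detail_tokens  # details load only on demand
    return total


print(context_cost(["database", "calendar"], {"query"}))  # 1340
print(context_cost(["database"], {"query"}))  # 1120
```

In this sketch the unused calendar server still costs 220 tokens until you turn it off.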

Use subagents. Subagents can run in parallel with your main agent, and each has a completely separate context window. For tasks where you only need the answer, like "where are the authentication endpoints located?", a subagent does the work and returns just a summary to your main agent, keeping your primary context clean.
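The key idea is isolation: the subagent's reading stays in its own context, and only a short answer comes back. This sketch uses a plain function and a keyword search as stand-ins for a real subagent; run_subagent and the file paths are hypothetical.

```python
def run_subagent(files, keyword):
    """Hypothetical subagent: reads every file, returns only a summary."""
    own_context = []  # separate from the main agent's context
    matches = []
    for path, text in files.items():
        own_context.append(text)  # file contents accumulate here only
        if keyword in text:
            matches.append(path)
    # own_context is discarded when the function returns.
    return "Found in: " + ", ".join(matches)


# Assumption: a tiny made-up codebase.
files = {
    "routes/auth.py": "def login(): ...  # authentication endpoint",
    "routes/users.py": "def list_users(): ...",
    "routes/orders.py": "def create_order(): ...",
}

main_context = ["Where are the authentication endpoints located?"]
main_context.append(run_subagent(files, "authentication"))
print(main_context[-1])  # Found in: routes/auth.py
```

The main context grows by one line, no matter how many files the subagent had to read.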

Try it now

In a session you've been working in for a while, run /context and find what takes up the most space. If you're continuing the same feature, run /compact. If you're starting something new, run /clear. Run /context again to see what changed.

Recap

Claude Code's context window is finite, so managing it matters. Use /compact to summarize long sessions and /clear to start fresh. To make the most of your context window, be specific with your prompts, check what's consuming your current context with /context, and delegate tasks to subagents when you only need the result.