Claude Academy
Quiz 1 of 1 · Claude Code 101
Course quiz
Quiz · 3 min
What is Claude Code?
    What is Claude Code?
    How Claude Code works
Your first prompt
    Installing Claude Code
    Your first prompt
Daily workflows
    The explore → plan → code → commit workflow
    Context management
    Code review
Customizing Claude Code
    The CLAUDE.md file
    Subagents
    Skills
    MCP
    Hooks
Quiz
    Course quiz
Completion badge