Hooks

Hooks let you run commands at specific points in Claude Code's lifecycle. The key difference between hooks and everything else covered in this course is that hooks are deterministic: they run every time their trigger fires, whether or not Claude remembers to do so.

Why Use Hooks

You can tell Claude in your CLAUDE.md to run Prettier after every file edit. Most of the time it will. But sometimes it won't. A hook makes it happen every single time, no exceptions.

Common use cases include:

  • Auto-formatting after file edits
  • Logging all executed commands for compliance
  • Blocking dangerous operations like modifying production files
  • Sending yourself notifications when Claude finishes a task

How They Work

Hooks are configured in your settings.json. You pick an event, optionally set a matcher for which tools it applies to, and provide a command to run. Some of the most common events are:

  • PreToolUse: runs before a tool call
  • PostToolUse: runs after a tool call completes
  • UserPromptSubmit: runs when you submit a prompt, before Claude processes it
  • Stop: runs when Claude finishes responding
  • Notification: runs when Claude sends a notification

These are just a few of the events you can hook into. Claude Code supports many more; see the hooks reference for the full list.

You configure hooks by editing settings.json directly. The /hooks command inside Claude Code opens a read-only list of your configured hooks, so you can check that a new one shows up.

[Image: the settings.json file inside the .claude directory with hooks configuration]
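To see how the event, matcher, and command fit together, here is a minimal sketch that adds a command-logging hook to .claude/settings.json using jq. It assumes the shell tool is named Bash and that its input carries the command in tool_input.command. The log path $HOME/claude-bash.log is a hypothetical name.

```shell
# Create an empty settings file only if none exists yet.
mkdir -p .claude
[ -f .claude/settings.json ] || echo '{}' > .claude/settings.json

# Command: append each shell command to a log.
# Assumed: tool_input.command field. Hypothetical: $HOME/claude-bash.log.
hook_cmd='jq -r ".tool_input.command" >> "$HOME/claude-bash.log"'

# Event: PostToolUse. Matcher: Bash (assumed tool name).
# "+=" appends, so existing PostToolUse entries are kept.
jq --arg cmd "$hook_cmd" \
  '.hooks.PostToolUse += [{matcher: "Bash", hooks: [{type: "command", command: $cmd}]}]' \
  .claude/settings.json > .claude/settings.json.tmp &&
  mv .claude/settings.json.tmp .claude/settings.json
```

Writing to a temporary file first means settings.json is only replaced if jq succeeds.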

A Practical Example

The most common hook auto-formats files after edits. Set a PostToolUse hook with a matcher of "Edit|Write" so it fires after Claude uses the Edit or Write tool. The command runs whichever formatter your project uses. For Prettier, add this to .claude/settings.json (the command needs jq to read the file path from the JSON the hook receives on stdin):

```json
{
  "hooks": {
    "PostToolUse": [
      {
        "matcher": "Edit|Write",
        "hooks": [
          {
            "type": "command",
            "command": "file=$(jq -r '.tool_input.file_path') && npx prettier --write -- \"$file\""
          }
        ]
      }
    ]
  }
}
```

To test it, ask Claude to edit a file, then check that the file was reformatted.
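You can also dry-run the path extraction without involving Claude. This is a rough sketch: the payload is a trimmed-down stand-in for what the hook receives (the tool_name field is assumed, and real payloads likely carry more fields), and src/my file.ts is a hypothetical path.

```shell
# Simulated hook input (assumed shape; the file path is hypothetical).
payload='{"tool_name":"Edit","tool_input":{"file_path":"src/my file.ts"}}'

# Same jq extraction the hook command performs on stdin.
file=$(printf '%s' "$payload" | jq -r '.tool_input.file_path')

# Dry run: echo prints the Prettier command instead of executing it.
echo npx prettier --write -- "$file"
```

The quotes around "$file" keep a path with spaces as a single argument. Drop the echo and point the payload at a real file to run the formatter.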

Blocking with PreToolUse

PreToolUse hooks can block tool calls before they execute. Your hook receives the tool name and input as JSON on stdin. The exit code determines the behavior:

  • Exit code 0: proceed normally.
  • Exit code 2: block the action. The stderr message is fed back to Claude so it knows why the call was blocked and can adjust.
  • Any other exit code: a non-blocking error that is shown to you but doesn't stop the tool call.
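Here is a minimal sketch of those exit codes in action: a script meant for a PreToolUse hook with an "Edit|Write" matcher that refuses to touch production config. The script name protect-prod.sh and the config/production directory are hypothetical, and the sample payload is a simplified stand-in for real hook input.

```shell
mkdir -p .claude/hooks

# Hypothetical script name and protected directory.
cat > .claude/hooks/protect-prod.sh <<'EOF'
#!/bin/sh
# Read the target path from the JSON on stdin; block if parsing fails.
file=$(jq -r '.tool_input.file_path // empty') || {
  echo "Blocked: could not parse hook input." >&2
  exit 2
}

case "$file" in
  config/production/* | */config/production/*)
    # stderr explains the block to Claude; exit code 2 stops the call.
    echo "Blocked: $file is production config." >&2
    exit 2
    ;;
esac

# Anything else proceeds normally.
exit 0
EOF
chmod +x .claude/hooks/protect-prod.sh

# Try it with a simulated payload; the echo runs only on a nonzero exit.
echo '{"tool_input":{"file_path":"config/production/db.yml"}}' |
  .claude/hooks/protect-prod.sh || echo "exit code: $?"
```

The parse failure also exits with 2 on purpose. Since other nonzero codes don't block, a guard that simply crashed would let the edit through.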

This is how you enforce hard rules. Block writes to a production config directory. Block bash commands that contain rm -rf. Block commits to main. Use it for whatever your team needs guaranteed, not just suggested.
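The rm -rf and commit-to-main rules could look something like this sketch, written for a PreToolUse hook on shell commands. It assumes the command arrives in tool_input.command and that the hook runs inside the repository being committed to. The script name guard-bash.sh is hypothetical.

```shell
mkdir -p .claude/hooks

# Hypothetical script name.
cat > .claude/hooks/guard-bash.sh <<'EOF'
#!/bin/sh
# Print the reason to stderr and block the tool call.
block() {
  echo "Blocked: $1" >&2
  exit 2
}

# Assumed field: tool_input.command holds the shell command.
cmd=$(jq -r '.tool_input.command // empty') || block "could not parse hook input."

case "$cmd" in
  *"rm -rf"*)
    block "commands containing rm -rf are not allowed."
    ;;
  *"git commit"*)
    # Only block the commit when the current branch is main.
    if [ "$(git branch --show-current 2>/dev/null)" = "main" ]; then
      block "create a feature branch instead of committing to main."
    fi
    ;;
esac

exit 0
EOF
chmod +x .claude/hooks/guard-bash.sh
```

Plain substring matching is easy to read but narrow: rm -fr, for example, would slip past it, so extend the patterns to fit your team's rules.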

[Image: a settings.json file showing PreToolUse and PostToolUse hooks with matchers and commands]

Sharing Hooks with Your Team

Hooks configured in .claude/settings.json are project-level and can be checked into your repo. This means your entire team gets the same hooks automatically. Use the CLAUDE_PROJECT_DIR environment variable in your commands to reference scripts stored in your project, so they work regardless of Claude's current working directory.
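As a small sketch, this registers a project script by way of CLAUDE_PROJECT_DIR. It needs jq. The script path .claude/hooks/team-check.sh is hypothetical, and the Bash matcher assumes that is the name of the shell tool.

```shell
# Create an empty settings file only if none exists yet.
mkdir -p .claude
[ -f .claude/settings.json ] || echo '{}' > .claude/settings.json

# Single quotes store the variable literally, so it expands when the hook
# runs rather than now. Hypothetical script: team-check.sh.
hook_cmd='"$CLAUDE_PROJECT_DIR"/.claude/hooks/team-check.sh'

# Append a PreToolUse entry (assumed tool name: Bash), keeping existing ones.
jq --arg cmd "$hook_cmd" \
  '.hooks.PreToolUse += [{matcher: "Bash", hooks: [{type: "command", command: $cmd}]}]' \
  .claude/settings.json > .claude/settings.json.tmp &&
  mv .claude/settings.json.tmp .claude/settings.json
```

The double quotes around the variable protect checkouts whose path contains spaces. Commit both .claude/settings.json and the script so every clone has the pair.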

Recap

Hooks give you deterministic control over Claude Code's behavior. Use PostToolUse for auto-formatting and logging. Use PreToolUse to block dangerous operations. Configure them in settings.json and view them with /hooks. And check them into your repo so your team gets them too.

If something needs to happen every time without fail, don't put it in a prompt. Put it in a hook.