How Claude Code works

Lesson 2 · 5 min

Unlike a typical chat application, Claude Code can read your files, edit them, and run commands instead of only replying with text. Understanding how it works under the hood will help you use it more effectively.

The Agentic Loop

Claude Code is best explained through the agentic loop:

  1. You enter a prompt into Claude Code.
  2. Claude Code gathers the context it needs by calling the model, which returns either text or a tool call for Claude Code to execute.
  3. It takes action, such as editing a file or running a command.
  4. It verifies the results and checks whether they achieve what your prompt asked for.
  5. If they do, Claude finishes and waits for the next prompt. If they don't, it loops back and tries again until the results are complete and verified.
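
The steps above can be sketched in a few lines of Python. This is a minimal illustration of the loop's shape, not Claude Code's actual implementation. The names (run_agent, ToolCall, read_file, write_file), the turn limit, the in-memory file, and the scripted stand-in for the model are all hypothetical.

```python
from dataclasses import dataclass


@dataclass
class ToolCall:
    """Hypothetical shape of a tool request returned by the model."""
    name: str
    args: dict


def run_agent(prompt, model, tools, verify, max_turns=10):
    """Hypothetical agentic loop; max_turns is an assumed safety limit."""
    history = [("user", prompt)]  # Step 1: your prompt starts the history.
    for _ in range(max_turns):
        reply = model(history)  # Step 2: the model returns text or a tool call.
        if isinstance(reply, ToolCall):
            # Step 3: execute the tool and record its output as new context.
            history.append(("tool", tools[reply.name](**reply.args)))
            continue
        history.append(("assistant", reply))
        if verify():  # Step 4: check the result against the goal.
            return history  # Step 5: finished, wait for the next prompt.
        history.append(("feedback", "Verification failed, try again."))
    raise RuntimeError("turn limit reached")


# Hypothetical in-memory project and tools.
files = {"greet.txt": "helo"}


def read_file(path):
    return files[path]


def write_file(path, text):
    files[path] = text
    return "ok"


# Scripted stand-in for the model: the first fix is wrong, the second is right.
script = iter([
    ToolCall("read_file", {"path": "greet.txt"}),
    ToolCall("write_file", {"path": "greet.txt", "text": "hell"}),
    "Done.",
    ToolCall("write_file", {"path": "greet.txt", "text": "hello"}),
    "Done.",
])

history = run_agent(
    "Fix the typo in greet.txt",
    model=lambda history: next(script),
    tools={"read_file": read_file, "write_file": write_file},
    verify=lambda: files["greet.txt"] == "hello",
)
print(files["greet.txt"])  # hello
```

In this sketch the first "Done." does not end the run: the check fails, so the loop goes around again.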

At any point in this loop, you can add context, interrupt, or steer the model toward your goal.

[Diagram of the agentic loop: your prompt flows into a cycle of Gather context, Take action, and Verify results, and you can interrupt, steer, or add context at any point.]
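
One way to picture steering is an inbox that the agent checks before each turn. The sketch below assumes that design purely for illustration; run_with_steering, INTERRUPT, next_action, and the sample messages are hypothetical and do not describe how Claude Code handles input internally.

```python
import queue

INTERRUPT = object()  # Hypothetical sentinel meaning "stop now".


def run_with_steering(next_action, inbox, history, max_turns=10):
    """Hypothetical loop that picks up user input between turns."""
    for _ in range(max_turns):
        # Drain anything the user sent since the previous turn.
        while True:
            try:
                message = inbox.get_nowait()
            except queue.Empty:
                break
            if message is INTERRUPT:
                return "interrupted"
            history.append(("user", message))
        action = next_action(history)
        if action is None:  # The model has nothing left to do.
            return "done"
        history.append(("action", action))
    return "turn limit"


inbox = queue.SimpleQueue()


def next_action(history):
    """Stand-in for the model: follows the most recent user message."""
    actions = [text for role, text in history if role == "action"]
    latest = [text for role, text in history if role == "user"][-1]
    if not actions:
        # Simulate the user typing while the first action is in progress.
        inbox.put("Use tabs, not spaces")
    if len(actions) == 2:
        return None
    return f"edit following: {latest}"


history = [("user", "Reformat main.c")]
status = run_with_steering(next_action, inbox, history)
print(status)          # done
print(history[-1][1])  # edit following: Use tabs, not spaces
```

The message sent mid-run joins the history, so the next action follows the new instruction without restarting the task.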

Context

Claude has a context window that limits how much material (your conversation, file contents, command output, and so on) it can hold and reference at once. Once you reach that limit, Claude Code compacts your conversation: it automatically decides what to remove or summarize so the remaining content fits with room to keep working.
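
Here is a minimal sketch of one simple compaction strategy: keep the most recent messages intact and replace older ones with a summary. The strategy, the word count used as a stand-in for tokens, the limit of 50, and the names count_tokens, compact, and summarize are all assumptions, not Claude Code's actual method.

```python
def count_tokens(messages):
    """Assumption: one word counts as one token (real tokenizers differ)."""
    return sum(len(message.split()) for message in messages)


def summarize(messages):
    """Hypothetical stub: keeps the first three words of each message."""
    heads = [" ".join(message.split()[:3]) for message in messages]
    return "Summary: " + "; ".join(heads)


def compact(messages, limit, keep_recent):
    """Replace older messages with one summary once the limit is exceeded."""
    split = max(len(messages) - keep_recent, 0)
    if count_tokens(messages) <= limit or split == 0:
        return messages  # Fits already, or there is nothing old to summarize.
    return [summarize(messages[:split])] + messages[split:]


messages = [
    "Fix the failing login test",
    "file contents: " + "line " * 40,
    "test output: " + "trace " * 30,
    "The bug is a missing null check",
    "Apply the fix",
]
compacted = compact(messages, limit=50, keep_recent=2)
print(count_tokens(messages), "->", count_tokens(compacted))  # 89 -> 20
```

The crude summary drops the words "login test" from the first message, which shows the trade-off: summarizing frees space by giving up detail.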

Tools

Tools are the backbone of how agents work. Most AI assistants simply take text in and return text out. Tools let Claude Code execute code that moves a task closer to completion, whether that is reading a file, searching the web, or any number of other capabilities. Claude Code uses the model's understanding of your request to decide when to call a tool and how to use its output.
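
To make this concrete, the sketch below registers tools with a description the model could read, then dispatches a tool call and returns the result as text. The JSON call format, the tool decorator, dispatch, and both sample tools are hypothetical; they are not Claude Code's tool names or wire format.

```python
import json

TOOLS = {}  # Hypothetical registry: name -> description and function.
PROJECT = {"app.py": "import os\nprint(os.getcwd())\n"}  # In-memory files.


def tool(description):
    """Register a function together with a description for the model."""
    def register(fn):
        TOOLS[fn.__name__] = {"description": description, "run": fn}
        return fn
    return register


@tool("Return the contents of a file.")
def read_file(path):
    return PROJECT[path]


@tool("Return the lines of a file that contain a pattern.")
def search_file(path, pattern):
    return [line for line in PROJECT[path].splitlines() if pattern in line]


def dispatch(raw_call):
    """Run an assumed {"name": ..., "args": ...} call and return JSON text."""
    call = json.loads(raw_call)
    entry = TOOLS.get(call["name"])
    if entry is None:
        return json.dumps({"error": f"unknown tool: {call['name']}"})
    try:
        return json.dumps({"result": entry["run"](**call["args"])})
    except (KeyError, TypeError) as exc:
        # Report the failure as output so the model can try something else.
        return json.dumps({"error": f"{type(exc).__name__}: {exc}"})


found = dispatch(
    '{"name": "search_file", "args": {"path": "app.py", "pattern": "print"}}'
)
print(found)  # {"result": ["print(os.getcwd())"]}
```

The model chooses which tool to call; the surrounding program does the actual execution and hands the output back.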

Permissions

Claude Code has several permission modes:

  • Manual: Claude asks for explicit permission before editing a file or running a shell command.
  • Accept edits: Claude edits files and runs common filesystem commands like mkdir, mv, and rm without asking. Other commands still require approval.
  • Plan mode: Claude reads files and runs shell commands to explore, without editing your source files, and compiles a plan of action before starting any work.
  • Auto mode: Claude works without routine permission prompts while a classifier checks most actions in the background and blocks those that look irreversible, destructive, or aimed outside your environment. When something is blocked, Claude usually finds a safer approach or asks you for the go-ahead.
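
The Manual, Accept edits, and Auto modes can be read as a decision function that maps an action to allow, ask, or block. This is a simplified sketch, not Claude Code's permission logic. The names Mode, decide, and looks_risky are hypothetical, and a keyword check stands in for the classifier.

```python
import shlex
from enum import Enum


class Mode(Enum):
    MANUAL = "manual"
    ACCEPT_EDITS = "accept edits"
    AUTO = "auto"


FILESYSTEM_COMMANDS = {"mkdir", "mv", "rm"}  # Examples named in the lesson.


def looks_risky(command):
    """Hypothetical stand-in for the background classifier."""
    return "rm -rf" in command or "--force" in command


def is_filesystem_command(command):
    """Checks a single command against the examples named in the lesson."""
    words = shlex.split(command)
    return bool(words) and words[0] in FILESYSTEM_COMMANDS


def decide(mode, kind, command=""):
    """kind is "edit" or "shell"; returns allow, ask, or block."""
    if mode is Mode.AUTO:
        return "block" if looks_risky(command) else "allow"
    if mode is Mode.ACCEPT_EDITS:
        if kind == "edit" or is_filesystem_command(command):
            return "allow"
    return "ask"  # Manual mode, and every remaining command.


print(decide(Mode.MANUAL, "edit"))                        # ask
print(decide(Mode.ACCEPT_EDITS, "shell", "mkdir build"))  # allow
print(decide(Mode.ACCEPT_EDITS, "shell", "git push"))     # ask
print(decide(Mode.AUTO, "shell", "git push --force"))     # block
```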

Which mode a new session starts in depends on your Claude Code version and settings.

[Screenshot: Claude Code asking for permission before running a bash command.]

You can configure all of this in your settings file. Be cautious when skipping permissions — giving Claude Code free rein to run commands means a mistake could be harder to catch before it happens.
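
As a rough example, the snippet below builds and prints a small permissions configuration for a project's .claude/settings.json, using the permissions, defaultMode, allow, and deny keys.

```python
import json

# Permissions block for a project's .claude/settings.json.
settings = {
    "permissions": {
        "defaultMode": "acceptEdits",   # Value for "Accept edits".
        "allow": ["Bash(git status)"],  # Example: run this without asking.
        "deny": ["Read(./.env)"],       # Example: block reads of .env.
    }
}

# Print the JSON instead of writing it, so no existing file is overwritten.
text = json.dumps(settings, indent=2)
print(text)
```

Allowing a few specific, low-risk commands cuts down on prompts. In Accept edits mode, file edits and common filesystem commands like mkdir, mv, and rm also run without asking, while other commands still require approval.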

Recap

Claude Code combines an agentic loop, a managed context window, tools, and configurable permissions, all inside your terminal. It can read your codebase, take action, and verify its own work. That's what makes it fundamentally different from a chat window.