The CLAUDE.md file

Lesson 8 · 10 min

One of the most useful features in Claude Code is the CLAUDE.md file. It gives Claude Code persistent memory about your project.

The Problem It Solves

When you open Claude Code without a CLAUDE.md file, it starts fresh every time. It has to re-explore your codebase, work out which dependencies the project needs, and discover which features are already implemented. Sometimes it fills the gaps with assumptions, and those make it harder to steer Claude in the right direction.

CLAUDE.md solves this. It's a Markdown file you add to the root of your project, and Claude Code reads it automatically every time you start a session. Its contents are appended to your prompt, so Claude sees them without you having to paste them in. Think of it as an onboarding script for your codebase.
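
As a mental model, here is a minimal sketch of that behavior, not Claude Code's actual implementation. The `buildPrompt` helper and the in-memory `ProjectFiles` stand-in for your project root are hypothetical and made for illustration.

```typescript
// Hypothetical stand-in for the project root: file path -> file contents.
type ProjectFiles = Record<string, string | undefined>;

// Hypothetical helper: append CLAUDE.md (if it exists) to the user's request.
function buildPrompt(request: string, project: ProjectFiles): string {
  const memory = project["CLAUDE.md"];
  if (memory === undefined) {
    return request; // No CLAUDE.md: the request carries no project context.
  }
  return `${request}\n\n${memory.trim()}`;
}

const withoutMemory = buildPrompt("Add a login form.", {});
const withMemory = buildPrompt("Add a login form.", {
  "CLAUDE.md": "- Prefer named exports\n",
});

console.log(withoutMemory);
console.log(withMemory);
```

The request is identical in both calls, but only the second one carries the project's convention along with it.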

An Example

Here's what a typical CLAUDE.md file looks like:

```markdown
# Project

This is a Next.js 15 app using the App Router, Tailwind, and Drizzle ORM.

# Commands
- Dev server: `pnpm dev`
- Run tests: `pnpm test`
- Lint: `pnpm lint`

# Code Style
- Use 2-space indentation
- Prefer named exports
- All API routes go in app/api/
- Use server actions instead of API routes where possible
```

It's straightforward: the stack, the commands, and the style rules. Now if you ask Claude Code to create a React component, it already knows to style it with Tailwind and to follow your code conventions.

[Image: A CLAUDE.md file open in VS Code showing project info, commands, and code style rules]

CLAUDE.md is for Teams

You can (and should) commit your CLAUDE.md to version control so your team benefits from it. Memory files form a hierarchy based on who they're for:

  • Project-level CLAUDE.md lives in the root directory of your project and is shared with the team.

  • User-level CLAUDE.md lives in your configuration folder (~/.claude/CLAUDE.md). It is just for you and applies across all your projects, so put your personal preferences here.
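
One way to picture the two levels working together is the sketch below. The user-level file sits at `~/.claude/CLAUDE.md`. The `collectMemory` helper, the in-memory `Disk` type, and the sample rules are hypothetical and do not reflect Claude Code's internals.

```typescript
// Hypothetical stand-in for the file system: path -> contents.
type Disk = Record<string, string | undefined>;

// The personal file and the shared project file.
const MEMORY_PATHS = ["~/.claude/CLAUDE.md", "./CLAUDE.md"];

// Hypothetical helper: join whichever memory files exist, skipping the rest.
function collectMemory(disk: Disk): string {
  return MEMORY_PATHS
    .map((path) => disk[path])
    .filter((text): text is string => text !== undefined)
    .map((text) => text.trim())
    .join("\n\n");
}

// Two teammates share the committed project file; only one has a user file.
const projectFile = "- Use 2-space indentation\n";
const yourMemory = collectMemory({
  "~/.claude/CLAUDE.md": "- Keep explanations short\n",
  "./CLAUDE.md": projectFile,
});
const teammateMemory = collectMemory({ "./CLAUDE.md": projectFile });

console.log(yourMemory);
console.log(teammateMemory);
```

Both people get the indentation rule because it's committed with the project, while the personal preference stays on your machine.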

Tips

Save corrections to memory. If you find yourself making the same correction repeatedly (for example, telling Claude to always use server actions instead of API routes), explicitly ask Claude to save that rule to memory. The next time you open the project, it will already know the rule.

[Image: Asking Claude to save a rule to the CLAUDE.md file: always use server actions instead of API routes]
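
Saving a rule comes down to a small text edit to the file. The sketch below approximates that edit, assuming `# ` section headings and `- ` bullets. The `saveRule` helper is hypothetical, and Claude may word or place the rule differently.

```typescript
// Hypothetical helper: add a bullet at the end of a "# Section" block.
function saveRule(memory: string, section: string, rule: string): string {
  const bullet = `- ${rule}`;
  const lines = memory.trimEnd().split("\n");
  if (lines.includes(bullet)) return memory; // Already saved; change nothing.

  const start = lines.indexOf(`# ${section}`);
  if (start === -1) {
    // The section doesn't exist yet, so create it at the end of the file.
    return [...lines, "", `# ${section}`, bullet].join("\n") + "\n";
  }

  // Advance to the next top-level heading (or the end of the file).
  let end = start + 1;
  while (end < lines.length && !lines[end].startsWith("# ")) end++;
  // Step back over blank lines so the bullet joins the existing list.
  while (lines[end - 1] === "") end--;

  lines.splice(end, 0, bullet);
  return lines.join("\n") + "\n";
}

const original =
  "# Code Style\n- Prefer named exports\n\n# Commands\n- Lint: `pnpm lint`\n";
const rule = "Always use server actions instead of API routes";
const updated = saveRule(original, "Code Style", rule);

console.log(updated);
```

Skipping a rule that's already present keeps the file from accumulating duplicates.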

Reference project docs. If your project has documentation you want Claude to consult, point to it from CLAUDE.md with the @ symbol followed by the file path:

```markdown
## README.md

Please read if you need more info: @README.md
```

Start without one. We recommend starting a project without a CLAUDE.md file so you can see where you repeatedly have to course-correct the model. Writing down only those corrections keeps your CLAUDE.md compact and limited to what Claude needs. When you're ready, run /init to have Claude generate one for you.

Try it now

Pick a project with no CLAUDE.md and run /init. Read what Claude wrote and cut any line you wouldn't bother telling a new teammate. Add one correction you find yourself repeating, then start a new session and ask for something that correction covers. Did Claude follow it?

Recap

The difference between a frustrating Claude Code session and a productive one often comes down to context, and the CLAUDE.md file is how you provide it. Start with your stack, your preferences, and your commands, then build from there.