The explore → plan → code → commit workflow

Lesson 5 · 8 min

If you take one thing away from this course, let it be this workflow: Explore, Plan, Code, and Commit. Without it, most people jump straight to asking Claude to write code, which means more course-correcting later on.

Explore and Plan

The fastest way to handle these first two steps is with plan mode. In plan mode, Claude can't edit files. Instead, it reads files and runs shell commands to explore the codebase, gathering the information it needs to decide how to tackle the implementation.

To enter plan mode, press Shift + Tab until the status bar shows "plan mode on."

[Image: Claude Code status bar showing plan mode on, with shift+tab to cycle]

Then write a prompt like:

"I need to add WebP conversion to our image upload pipeline. Figure out where in the pipeline it should happen, whether we need new dependencies, and how to approach it."

Claude will read the relevant files, run some web searches, and give you a plan of action. Review the plan and decide whether it meets your criteria. If it doesn't, ask Claude to revise the specific areas that fall short.

[Image: Claude Code presenting the plan with options to approve, revise areas, or ask questions]

This is the best place to course-correct, because no code has been written yet. If you just want a general summary of your codebase and don't intend to make changes afterward, you can also run the explore subagent outside of plan mode.
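
If you often start sessions this way, you may want to launch straight into plan mode instead of cycling with Shift + Tab. Here is a minimal sketch, assuming the claude command is on your PATH and your version accepts the --permission-mode flag with the value plan (check claude --help to confirm). The plan_command helper is hypothetical, and the script only prints the command rather than running it.

```python
import shlex


def plan_command(prompt: str) -> list[str]:
    """Hypothetical helper: build the arguments for a session that starts in plan mode."""
    # Assumption: `claude` is on PATH and supports `--permission-mode plan`.
    # The prompt is passed as one argument so its spaces and punctuation survive.
    return ["claude", "--permission-mode", "plan", prompt]


prompt = (
    "I need to add WebP conversion to our image upload pipeline. "
    "Figure out where in the pipeline it should happen, whether we need "
    "new dependencies, and how to approach it."
)

# Print a shell-quoted version of the command that you can paste into a terminal.
print(shlex.join(plan_command(prompt)))
```

The sketch aims for an interactive session rather than a one-shot run, since the value of this step is being able to review the plan and ask for revisions.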

Code

Once the plan looks good, select "approve" to accept it and let Claude work through the plan's steps. Your permission mode determines how Claude proceeds: it can ask you at each step, auto-accept file edits, or run in auto mode, where a background safety check screens most actions.
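
If you settle on a preferred mode, it may be worth storing it as a default. The sketch here assumes a JSON settings file such as .claude/settings.json with a permissions.defaultMode key, and assumes the three behaviors map to the identifiers default, acceptEdits, and auto. Confirm those names against the documentation for your version. The with_default_mode helper is hypothetical.

```python
import json

# Assumption: these identifiers match the modes supported by your version.
MODES = {
    "default": "ask at each step",
    "acceptEdits": "auto-accept file edits",
    "auto": "background safety check screens most actions",
}


def with_default_mode(settings: dict, mode: str) -> dict:
    """Hypothetical helper: return a copy of settings with the default mode set."""
    if mode not in MODES:
        raise ValueError(f"unknown mode: {mode}")
    # Merge into the existing permissions so other entries are preserved.
    # Assumption: the key is permissions.defaultMode.
    permissions = {**settings.get("permissions", {}), "defaultMode": mode}
    return {**settings, "permissions": permissions}


existing = {"permissions": {"allow": ["Read"]}}  # illustrative starting settings
print(json.dumps(with_default_mode(existing, "acceptEdits"), indent=2))
```

Merging rather than overwriting keeps any permission rules that were already in the file.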

Claude will do its best to troubleshoot before considering the plan "finished," but at times you'll need to step in. This is where plan mode pays off: after execution, you still have the context of how you reached the results, which helps you guide Claude's next decisions.

A few tips to make the coding phase smoother:

  • Define success criteria. For Claude to be confident in its results, it needs to be clear on what "correct" looks like. Make this explicit when writing your plan.

  • Add tools. Giving Claude the tools it needs to finish a task on its own removes a lot of back and forth. For example, if you're building web UIs, install the Claude in Chrome extension so Claude Code can control a browser tab and test the UI directly.

    [Image: The Claude in Chrome extension page in the Chrome Web Store]

  • Include a test suite. Give Claude tests it can continuously validate against; it can even write them for you. Before handing them off, make sure the tests are a reliable source of truth, so a passing run doesn't hide broken code (a false positive).
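
The first and last tips can be combined: write the success criteria as checks, then confirm the checks fail on code you know is wrong. This is a rough sketch for the WebP example, assuming a converter that takes and returns bytes. The two criteria, the sample data, and all function names are hypothetical.

```python
from typing import Callable

# Hypothetical fixture: a PNG signature plus padding, not a decodable image.
PNG_SAMPLE = b"\x89PNG\r\n\x1a\n" + b"\x00" * 64


def is_webp(data: bytes) -> bool:
    """WebP files start with 'RIFF', a 4-byte size field, then 'WEBP'."""
    return data[:4] == b"RIFF" and data[8:12] == b"WEBP"


def check_converter(convert: Callable[[bytes], bytes], source: bytes) -> list[str]:
    """Return the success criteria (assumed for illustration) that were not met."""
    output = convert(source)
    failures = []
    if not is_webp(output):
        failures.append("output is not WebP")
    if len(output) > len(source):
        failures.append("output is larger than the input")
    return failures


def passthrough(data: bytes) -> bytes:
    """Deliberately broken converter: returns its input unchanged."""
    return data


# If this list were empty, the checks would be passing broken code.
print(check_converter(passthrough, PNG_SAMPLE))  # ['output is not WebP']
```

A header check only confirms the container format, so a real suite would likely use actual image files and also verify that the output decodes.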

Commit

Once you've tested the changes yourself and are happy with the results, it's time to commit and push your code. Before you commit, run a code-reviewer subagent over your work. A subagent brings a fresh pair of eyes to the codebase because it doesn't carry the bias the main agent might have picked up during the session.

[Image: A code-reviewer subagent running in Claude Code, reading files and reviewing recent changes]
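
One way to make such a reviewer reusable is to save its definition in the project. This minimal sketch assumes project subagents are Markdown files in .claude/agents with name, description, and tools fields in the frontmatter. The reviewer's instructions, the tool list, and the install_reviewer helper are illustrative choices, not an official definition.

```python
from pathlib import Path

# Assumption: subagents are Markdown files with YAML frontmatter.
# The wording and tool list here are illustrative.
REVIEWER = """\
---
name: code-reviewer
description: Reviews recent changes before a commit.
tools: Read, Grep, Glob, Bash
---
You are a code reviewer. Run git diff to see the recent changes, then read
the affected files. Report bugs, missing tests, and unclear code, ordered by
severity. Do not modify any files.
"""


def install_reviewer(project_root: Path) -> Path:
    """Hypothetical helper: write the reviewer definition and return its path."""
    # Assumption: project-level subagents live in .claude/agents/.
    path = project_root / ".claude" / "agents" / "code-reviewer.md"
    path.parent.mkdir(parents=True, exist_ok=True)
    path.write_text(REVIEWER, encoding="utf-8")
    return path
```

Calling install_reviewer(Path(".")) from the project root creates the file. The tool list leaves out editing tools so the reviewer reports issues instead of fixing them, though Bash is included for git diff and could still change files, which is why the instructions also forbid it.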

Then have Claude generate a commit message in your style. Rinse and repeat for the next change.
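
A simple way to convey "your style" is to show Claude your recent commit subjects next to the staged changes. The sketch here assumes git is installed and that you run it inside a repository with at least one commit. The function names, the prompt wording, and the default of ten examples are hypothetical.

```python
import subprocess


def git(*args: str) -> str:
    """Run a git command and return its output, raising if it fails."""
    result = subprocess.run(["git", *args], capture_output=True, text=True, check=True)
    return result.stdout


def commit_prompt(recent_subjects: list[str], staged_diff: str) -> str:
    """Hypothetical helper: pair style examples with the changes to describe."""
    if not staged_diff.strip():
        raise ValueError("nothing is staged")
    examples = "\n".join(f"- {subject}" for subject in recent_subjects)
    return (
        "Write a commit message for the diff, matching the style of these "
        f"recent commits:\n{examples}\n\nDiff:\n{staged_diff}"
    )


def prompt_from_repo(count: int = 10) -> str:
    """Collect the last `count` subject lines and the staged diff (count is an assumption)."""
    subjects = git("log", f"-{count}", "--format=%s").splitlines()
    return commit_prompt(subjects, git("diff", "--staged"))
```

After staging your changes, print(prompt_from_repo()) gives you text to paste into the session. You could also ask Claude to look at the git history itself; the sketch just makes the inputs explicit.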

Recap

To be effective with Claude Code, follow the Explore, Plan, Code, and Commit workflow:

  • Explore gives Claude the context it needs about your project.
  • Plan produces a course of action that Claude uses to measure success.
  • Code is the back and forth between you and Claude until you settle on the final outcome.
  • Commit is where you review and push your code so you can start on your next feature.