What is Claude Code?

Lesson 15 min

Claude Code is an agentic coding tool that understands your codebase, edits your files, runs commands, and integrates with your existing developer tools to help you get things done faster. It's available in your terminal, Visual Studio Code, JetBrains IDEs, and the Claude Desktop app, as well as on the web.

What Separates Claude Code from Claude?

If you've used Claude.ai before, you might be wondering what makes Claude Code different. Unlike Claude.ai, Claude Code has direct access to your files, your terminal, and your entire codebase. You don't have to copy and paste code back and forth, because Claude Code makes the changes in your project itself.

The key differentiator is that Claude Code works as an AI Agent.

What is an Agent?

An AI Agent is software that can interact with its environment and perform actions to complete a defined goal. At its core, an agent is a large language model running in a loop in real time: the model chooses an action, observes the result, and uses that result to decide what to do next. AI Agents can use tools, external services, or even other AI Agents to help reach their goals.
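
To make the loop concrete, here is a minimal sketch of a model calling a tool and acting on the result. It is an illustration, not Claude Code's actual implementation: fake_model, read_file, FILES, the message format, and max_steps are all hypothetical, and fake_model is a scripted stand-in for a real language model.

```python
from typing import Callable

# Hypothetical environment: an in-memory "project" with a single file.
FILES = {"config.txt": "port=8080"}

# Hypothetical tool registry mapping a tool name to a callable.
TOOLS: dict[str, Callable[[str], str]] = {
    "read_file": lambda path: FILES.get(path, "error: file not found"),
}


def fake_model(history: list[dict]) -> dict:
    """Scripted stand-in for an LLM: request one tool call, then answer."""
    last = history[-1]
    if last["role"] == "user":
        return {"type": "tool_call", "tool": "read_file", "arg": "config.txt"}
    return {"type": "answer", "text": f"The config file contains: {last['content']}"}


def run_agent(goal: str, max_steps: int = 5) -> str:
    """Loop until the model gives a final answer or the step limit is hit."""
    history = [{"role": "user", "content": goal}]
    for _ in range(max_steps):
        action = fake_model(history)
        if action["type"] == "answer":
            return action["text"]
        # Run the requested tool and feed its output back to the model.
        result = TOOLS[action["tool"]](action["arg"])
        history.append({"role": "tool", "content": result})
    raise RuntimeError("step limit reached without an answer")


print(run_agent("Which port does the app use?"))
# The config file contains: port=8080
```

The step limit is a design choice in this sketch that keeps a confused model from looping forever.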

What Can Claude Code Actually Do?

In practice, Claude Code can:

  • Read and understand your codebase. You can ask Claude Code to explain a feature or trace a bug throughout your code.
  • Edit files across your project. Claude Code can refactor a function and update every file that references it.
  • Run terminal commands. It can execute your build script, run your tests, install packages, and use the output to decide what to do next.
  • Search the web. If it needs documentation or the latest API references, it can look them up for you.
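
Editing files and running commands often work together: make a change everywhere, run a check, and let the result drive the next step. The sketch below imitates that pattern with a simple whole-word regex rename, which is cruder than a real refactor and is not how Claude Code is confirmed to work. The helpers rename_symbol and run_check and the sample files are hypothetical.

```python
import re
import subprocess
import sys
import tempfile
from pathlib import Path


def rename_symbol(root: Path, old: str, new: str) -> list[str]:
    """Hypothetical helper: replace whole-word matches in every .py file."""
    pattern = re.compile(rf"\b{re.escape(old)}\b")
    changed = []
    for path in sorted(root.rglob("*.py")):
        text = path.read_text()
        updated = pattern.sub(new, text)
        if updated != text:
            path.write_text(updated)
            changed.append(path.name)
    return changed


def run_check(root: Path, script: str) -> bool:
    """Hypothetical helper: run a script and report whether it exited with 0."""
    result = subprocess.run(
        [sys.executable, script], cwd=root, capture_output=True, text=True
    )
    return result.returncode == 0


with tempfile.TemporaryDirectory() as tmp:
    root = Path(tmp)
    # Hypothetical sample project: one definition and one file that uses it.
    (root / "utils.py").write_text("def calc(x):\n    return x * 2\n")
    (root / "check.py").write_text("from utils import calc\nassert calc(2) == 4\n")

    changed = rename_symbol(root, "calc", "double")
    passed = run_check(root, "check.py")

print(changed)  # ['check.py', 'utils.py']
# The command's outcome decides the next step.
print("done" if passed else "investigate the failure")  # done
```

A regex rename also touches comments and strings that contain the same word, which is one reason to run a check after the edit.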

Using Claude Code Effectively

To use Claude Code effectively, keep these three concepts in mind:

The context window. Think of this as Claude's working memory. It can hold a lot, but not everything at once. This is where the "agentic" aspect comes in: Claude searches your codebase strategically for the parts that answer the question, instead of loading the entire thing into context.
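
One way to picture this is a search that keeps only the matching lines and their neighbors, and stops at a size limit. This is a minimal sketch, not Claude Code's search strategy: find_snippets, radius, budget, and the sample repo are hypothetical, and a character count stands in for the tokens that actually measure a context window.

```python
def find_snippets(
    files: dict[str, str], term: str, radius: int = 1, budget: int = 200
) -> list[str]:
    """Hypothetical helper: collect matches plus nearby lines within a budget."""
    snippets: list[str] = []
    used = 0  # Characters spent so far (assumed stand-in for tokens).
    for name, text in files.items():
        lines = text.splitlines()
        for i, line in enumerate(lines):
            if term not in line:
                continue
            # Keep `radius` lines on each side of the match.
            window = lines[max(0, i - radius) : i + radius + 1]
            snippet = f"{name}:{i + 1}\n" + "\n".join(window)
            if used + len(snippet) > budget:
                return snippets  # Stop before exceeding the budget.
            snippets.append(snippet)
            used += len(snippet)
    return snippets


# Hypothetical repo: one small relevant file and one large irrelevant file.
repo = {
    "auth.py": "import hashlib\n\ndef login(user):\n    return check(user)\n",
    "data.py": "x = 0\n" * 10_000,
}

for snippet in find_snippets(repo, "def login"):
    print(snippet)
```

Only a few lines around the match in auth.py are returned, and the large data.py file takes up none of the budget.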

You control its permissions. Claude Code's permission modes let you choose how hands-on to be: it can ask you before running commands or making changes, or run in auto mode, where a background safety check screens most actions instead. You're always in control, whether you prefer a hands-on or hands-off approach.
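
The difference between the two approaches comes down to who approves an action. The sketch below is illustrative only: Mode, looks_safe, is_allowed, and RISKY_MARKERS are hypothetical names rather than Claude Code settings, and a keyword denylist is swapped in as a crude stand-in for the background safety check.

```python
from enum import Enum
from typing import Callable


class Mode(Enum):
    """Hypothetical modes mirroring the hands-on and hands-off styles."""

    ASK = "ask"
    AUTO = "auto"


# Assumption: a toy denylist, far simpler than a real safety check.
RISKY_MARKERS = ("rm -rf", "sudo ")


def looks_safe(command: str) -> bool:
    """Return True if the command contains none of the risky markers."""
    return not any(marker in command for marker in RISKY_MARKERS)


def is_allowed(command: str, mode: Mode, ask_user: Callable[[str], bool]) -> bool:
    """Decide whether a command may run under the chosen mode."""
    if mode is Mode.ASK:
        return ask_user(command)  # The user makes the call.
    return looks_safe(command)  # The automated check makes the call.


def decline(command: str) -> bool:
    """Stand-in for a user who rejects every prompt."""
    return False


print(is_allowed("pytest", Mode.ASK, decline))  # False
print(is_allowed("pytest", Mode.AUTO, decline))  # True
print(is_allowed("rm -rf build", Mode.AUTO, decline))  # False
```

A keyword list like this is easy to bypass, so treat it as a picture of the control flow rather than a security mechanism.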

It can make mistakes. Just like any tool, Claude Code isn't perfect. It might misunderstand your intent, introduce a bug, or over-engineer a solution. Staying in the loop helps you catch these early.

Recap

Claude Code is an agentic coding tool. It reads your codebase, edits your files, runs commands, and connects to external tools to help you ship faster. You can use it today in your terminal, VS Code, JetBrains IDEs, and the Claude Desktop app, as well as on the web.