Your first prompt

Lesson 4 · 6 min

You talk to Claude Code the way you would talk to any AI assistant. Before you enter a prompt, though, a few choices can protect your project from unwanted changes and make the work easier.

Choosing a Permission Mode

You can choose how much oversight to keep while Claude works. Press Shift + Tab to cycle between modes.

  • Manual mode: Claude asks permission each time it wants to edit a file or run a command.
  • Auto-accept mode: File edits and common filesystem commands like mkdir, mv, and rm are automatically approved, but other commands still require your permission.
  • Auto mode: Claude works without routine permission prompts while a background safety check screens most actions; when something is blocked, Claude usually finds a safer approach or asks you for the go-ahead.

There's no right or wrong answer. Pick the level of oversight you're comfortable with.
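
To compare the three modes side by side, here is a toy model of how each one treats an action. It only restates the descriptions in the list and is not Claude Code's real logic. The function name approval_for and the mode and action labels are made up for illustration.

```shell
# Toy model of the three permission modes; not Claude Code's real logic.
# Assumption: the function name and the mode/action labels are hypothetical.
approval_for() {
  mode=$1    # manual | auto-accept | auto
  action=$2  # edit | fs-command | other-command

  case "$mode:$action" in
    # Manual mode asks before every edit or command.
    manual:*) echo "asks you" ;;
    # Auto-accept approves edits and common filesystem commands (mkdir, mv, rm).
    auto-accept:edit | auto-accept:fs-command) echo "approved" ;;
    # Any other command in auto-accept mode still needs your permission.
    auto-accept:*) echo "asks you" ;;
    # Auto mode has no routine prompts; a background safety check screens most actions.
    auto:*) echo "no routine prompt" ;;
    *) echo "unknown mode: $mode" >&2; return 1 ;;
  esac
}

approval_for auto-accept fs-command     # prints: approved
approval_for auto-accept other-command  # prints: asks you
```

The two calls at the end show why auto-accept is a middle ground: routine file work goes through, and anything else still stops for you.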

[Screenshot: Claude Code in auto-accept mode, reading files and working through a task]

Plan Mode

Plan Mode is one of the modes you reach by cycling with Shift + Tab. It takes your prompt, then reads files and runs shell commands to analyze your codebase and research your suggested implementation, without editing your source files. It asks clarifying questions along the way, then returns a detailed plan that it can execute once you accept it.

Plan Mode is great for planning complex changes or doing a safe code review. You'll often ask Claude to build a feature that takes several steps, and this is exactly where Plan Mode excels.
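
If you already know you want a plan first, you may be able to start the session that way instead of cycling with Shift + Tab. This is a minimal sketch, assuming your installed version accepts the --permission-mode plan flag and an initial prompt as an argument. The helper name plan_in is hypothetical.

```shell
# Hypothetical helper: open a project in plan mode with an initial prompt.
# Assumption: this version of claude accepts --permission-mode plan.
plan_in() {
  project_dir=$1
  prompt=$2
  # The subshell keeps your own working directory unchanged afterwards,
  # and && skips launching claude if the directory does not exist.
  (cd "$project_dir" && claude --permission-mode plan "$prompt")
}

# Example (the path and prompt are placeholders):
# plan_in ~/my-app "Review this codebase and list any risky areas."
```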

[Screenshot: Claude Code with plan mode on, showing the status bar indicator]

Example: Add a Dark Mode Toggle

Let's walk through an example. Say you have an application that needs a dark mode toggle. Open a terminal in the root directory of your project and run claude. Press Shift + Tab until the status bar shows plan mode on, then write a prompt like:

My app needs a dark mode implemented across the entire app. Can you create a toggle switch on the header that allows a user to toggle between light mode and dark mode? I need you to find a good contrast color that works based on my existing light theme.

[Screenshot: Entering the dark mode prompt in Claude Code with plan mode enabled]

Let Claude plan it out, then review the plan. If it looks good, accept it and let Claude work through it. Depending on your permission mode, it may check in with you along the way. At the end, you can see exactly what Claude did and how it reached its conclusions.
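
One way to confirm the result for yourself is to ask your version control what changed. This sketch assumes the project is a Git repository with at least one commit, that the working tree was clean before Claude started, and that Claude has not committed its work. The helper name review_changes is hypothetical.

```shell
# Hypothetical helper: summarize what changed since the last commit.
# Assumption: run inside a Git repository that was clean before the session.
review_changes() {
  echo "== Files touched =="
  # Lists modified files and brand-new (untracked) files.
  git status --short

  echo "== Size of each change =="
  # Compares tracked files, staged or not, against the last commit.
  git --no-pager diff --stat HEAD
}

# Example: run review_changes from the project root once Claude finishes.
```

Both commands are needed because the diff covers only tracked files, so a new file Claude created and did not stage shows up in the status list alone.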

Try it now

Open a project you know well and run claude. Press Shift + Tab until the status bar shows plan mode on, then ask for one small change you'd make anyway. Before you accept the plan, check it: does it name the files you expected? If not, tell Claude what it missed and read the new plan.
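
For a short plan you can do this check by eye. For a longer one, a rough sketch like this can help, assuming you have pasted the plan into a text file. The helper name missing_from_plan, the sample plan text, and the file paths are all hypothetical.

```shell
# Hypothetical helper: print each expected file that the plan never mentions.
# Assumption: the plan has been saved to a plain text file.
missing_from_plan() {
  plan_file=$1
  shift
  for expected in "$@"; do
    # -F matches the path literally, so dots are not treated as wildcards.
    grep -qF -- "$expected" "$plan_file" || echo "$expected"
  done
}

# Example with a made-up one-line plan and made-up paths.
plan=$(mktemp)
echo "1. Add a toggle switch to src/Header.tsx" > "$plan"
missing_from_plan "$plan" src/Header.tsx src/theme.css  # prints: src/theme.css
rm -f "$plan"
```

Anything it prints is a file worth raising with Claude before you accept the plan.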

Recap

When using Claude Code, make your prompt as descriptive as possible. If you want to stay in the loop at every step, choose manual mode. Use Plan Mode to let Claude dig into the details of what you want to achieve before it changes any code.